# Example Servers
Source: https://modelcontextprotocol.io/examples

A list of example servers and implementations

This page lists Model Context Protocol (MCP) servers that demonstrate the protocol's capabilities and range of uses. These servers give Large Language Models (LLMs) secure access to tools and data sources.

## Reference implementations

These official reference servers demonstrate core MCP features and SDK usage:

### Current reference servers

* **[Everything](https://github.com/modelcontextprotocol/servers/tree/main/src/everything)** - Reference and test server with prompts, resources, and tools
* **[Fetch](https://github.com/modelcontextprotocol/servers/tree/main/src/fetch)** - Web content fetching and conversion for efficient LLM usage
* **[Filesystem](https://github.com/modelcontextprotocol/servers/tree/main/src/filesystem)** - Secure file operations with configurable access controls
* **[Git](https://github.com/modelcontextprotocol/servers/tree/main/src/git)** - Tools to read, search, and manipulate Git repositories
* **[Memory](https://github.com/modelcontextprotocol/servers/tree/main/src/memory)** - Knowledge graph-based persistent memory system
* **[Sequential Thinking](https://github.com/modelcontextprotocol/servers/tree/main/src/sequentialthinking)** - Dynamic and reflective problem-solving through thought sequences
* **[Time](https://github.com/modelcontextprotocol/servers/tree/main/src/time)** - Time and timezone conversion capabilities

### Additional example servers (archived)

The [servers-archived repository](https://github.com/modelcontextprotocol/servers-archived) contains example servers that are no longer actively maintained. They are provided for historical reference only.

## More servers

Visit the MCP Registry at [registry.modelcontextprotocol.io](https://registry.modelcontextprotocol.io/) for servers published by companies and community members.

## Getting started

### Using reference servers

Run TypeScript-based servers directly with `npx`:

```bash
npx -y @modelcontextprotocol/server-memory@2.2.2
```
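
A server started this way waits for a client on standard input, so it can look idle. The following is a minimal sketch for checking that it responds, assuming the server uses the stdio transport (one JSON-RPC message per line). The `mcp_initialize` helper, the `smoke-test` client name, the protocol version, and the two-second wait are illustrative assumptions.

```bash
# Hypothetical helper: send an MCP initialize request to the server command
# given as arguments, then print the first line the server writes to stdout.
mcp_initialize() {
  # Assumption: the server accepts or negotiates protocol version 2025-06-18.
  request='{"jsonrpc":"2.0","id":1,"method":"initialize","params":{"protocolVersion":"2025-06-18","capabilities":{},"clientInfo":{"name":"smoke-test","version":"0.0.1"}}}'

  # Keep stdin open for two seconds (an arbitrary choice) so the server
  # is less likely to see end-of-input before it replies.
  { printf '%s\n' "$request"; sleep 2; } | "$@" | head -n 1
}
```

For example, `mcp_initialize npx -y @modelcontextprotocol/server-memory@2.2.2` should print a JSON-RPC response describing the server's capabilities.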

Run Python-based servers with `uvx` (recommended), or install them with `pip`:

```bash
# Using uvx
uvx mcp-server-git@2026.11.27

# Using pip
pip install mcp-server-git==2026.11.27
python -m mcp_server_git
```
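
`pip` installs into whichever Python environment is active. One way to keep the server isolated is sketched here, assuming `python3` with the `venv` module on a Unix-like system. The `install_git_server` helper and its arguments are hypothetical.

```bash
# Hypothetical helper: install a pinned mcp-server-git into its own virtual
# environment and record the resolved package versions.
# Assumption: Unix layout, where the venv's executables live in bin/.
install_git_server() {
  version="$1"
  venv_dir="$2"
  lock_file="$3"

  python3 -m venv "$venv_dir" &&
    "$venv_dir/bin/pip" install "mcp-server-git==$version" &&
    "$venv_dir/bin/pip" freeze > "$lock_file"
}
```

For example, run `install_git_server 2026.11.27 .venv requirements.lock`, then start the server with `.venv/bin/python -m mcp_server_git`. Installing later with `pip install -r requirements.lock` reproduces the recorded versions, including dependencies.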

Always specify an exact version, as shown above. Check the package's npm or PyPI page for the current version, and update the pin when a security fix is released. The pin doesn't cover the package's dependencies, which can still resolve to newer versions on a fresh install. See [Local Server Security](/docs/tutorials/security/local-server-security#check-provenance-before-you-install).
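
The version check can also be scripted. This is a minimal sketch, assuming `npm`, `curl`, and `python3` are installed and that PyPI's JSON endpoint is reachable. The three function names are hypothetical.

```bash
# Hypothetical helper: report whether a pin matches the latest version.
# Returns 0 on a match and 1 otherwise.
compare_pin() {
  if [ "$2" = "$3" ]; then
    echo "$1: pin $2 is current"
  else
    echo "$1: pinned $2, latest is $3"
    return 1
  fi
}

# Hypothetical helper: look up the latest npm release. Returns 2 if the lookup fails.
check_npm_pin() {
  latest=$(npm view "$1" version) || return 2
  compare_pin "$1" "$2" "$latest"
}

# Hypothetical helper: look up the latest PyPI release. Returns 2 if the lookup fails.
# Assumption: the version is read from info.version in PyPI's JSON response.
check_pypi_pin() {
  latest=$(curl -fsS "https://pypi.org/pypi/$1/json" |
    python3 -c 'import json, sys; print(json.load(sys.stdin)["info"]["version"])') || return 2
  compare_pin "$1" "$2" "$latest"
}
```

For example, run `check_npm_pin @modelcontextprotocol/server-memory 2.2.2` or `check_pypi_pin mcp-server-git 2026.11.27`. The helpers only report a mismatch, which leaves room to review the release before changing the pin.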

### Configuring with Claude

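To use an MCP server with Claude, add an entry for it under the `mcpServers` key in your configuration file (`claude_desktop_config.json` for Claude Desktop). Replace the `/path/to/...` placeholders with real paths: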

```json
{
  "mcpServers": {
    "memory": {
      "command": "npx",
      "args": ["-y", "@modelcontextprotocol/server-memory@2.2.2"],
      "env": {
        "MEMORY_FILE_PATH": "/path/to/memory.jsonl"
      }
    },
    "filesystem": {
      "command": "npx",
      "args": [
        "-y",
        "@modelcontextprotocol/server-filesystem@2.4.1",
        "/path/to/allowed/files"
      ]
    }
  }
}
```
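
Python-based servers follow the same shape, with `uvx` as the command. This minimal sketch prints a configuration for the Git server, assuming the pinned version accepts a `--repository` flag. The `git_server_config` helper and the `/path/to/repo` path are hypothetical.

```bash
# Hypothetical helper: print a configuration for a pinned mcp-server-git.
# Arguments: version, repository path.
# Assumptions: the server accepts --repository, and the path contains no
# quotes or backslashes (values are inserted without JSON escaping).
git_server_config() {
  cat <<EOF
{
  "mcpServers": {
    "git": {
      "command": "uvx",
      "args": ["mcp-server-git@$1", "--repository", "$2"]
    }
  }
}
EOF
}

git_server_config 2026.11.27 /path/to/repo
```

Copy the `git` entry alongside any existing servers rather than overwriting the file. Running `python3 -m json.tool` on the edited file is a quick way to catch syntax errors such as a missing comma.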

## Additional resources

Visit our [GitHub Discussions](https://github.com/modelcontextprotocol/modelcontextprotocol/discussions) to engage with the MCP community.